# GitHub integration
Source: https://claude.com/docs/connectors/github/index

Add a GitHub repository to a conversation, or files and folders from a repository to a project, so Claude can read your code

The GitHub integration lets you add a GitHub repository to a conversation, or files and folders from a repository to a project, so Claude can read your code and answer development questions with that context. It's available on every plan, including Free, and works with public repositories and with private repositories you grant access to.

By the end of this page, you'll have added repository content to a chat or a project and asked Claude about it. Claude reads file names and contents only: it doesn't see commit history, pull requests, or issues.

> [!NOTE]
>
> If you want Claude to edit code, run commands, and open pull requests in your repository, see [Claude Code](https://code.claude.com/docs).

## Add repository content

You can add repository content to a single conversation or to a [project](https://support.claude.com/en/articles/9517075-what-are-projects), a workspace in Claude where several chats share the same background documents. Choose the tab below that matches where you want the content available.

> [tab] In a chat
>
> In a chat, the **Add from GitHub** option appears only after your GitHub account is connected to Claude. To connect your GitHub account, follow these steps:
>
> 1. Go to the [GitHub integration's page](https://claude.ai/customize/connectors/integration-github) in Claude.
> 2. Select **Connect** or **Add**, whichever the page shows for GitHub.
>
> After your GitHub account is connected, add a repository to a chat:
>
> **1. Open the add menu**
>
> In the conversation, select **+** at the lower left of the message box.
>
> **2. Choose GitHub**
>
> Select **Add from GitHub**.
>
> **3. Pick a repository**
>
> Search the repositories you have access to, or paste a repository URL.
>
> **4. Add the repository**
>
> Select **Add repository**. Claude adds the repository's URL to your message.
>
> **5. Send your message**
>
> Add your question to the message and send it.

> [tab] In a project
>
> You can add repository content only to a private project, one you haven't shared with other people. In a shared project, the **GitHub** option is dimmed and shows **Only accessible from private projects**.
>
> If your GitHub account isn't connected to Claude yet, selecting **GitHub** sends you to GitHub to sign in before you continue.
>
> **1. Open project knowledge**
>
> Open the project and, in its project knowledge section, select **+**.
>
> **2. Choose GitHub**
>
> Select **GitHub**.
>
> **3. Pick a repository**
>
> Search the repositories you have access to, or paste a repository URL.
>
> **4. Select files and folders**
>
> Use the file browser to select the files and folders you want Claude to read.
>
> **5. Add the files**
>
> Select **Add files**.
>
> The selected content is added to the project's knowledge.

## Grant Claude access to a private repository

When you pick a private repository that Claude doesn't have access to yet, or paste its URL, the **Add content from GitHub** dialog shows **Claude cannot access that resource. If you know that it exists, you may first need to grant or request access here.** The **here** link in that message opens the Claude GitHub App installation page on GitHub, where you have two options:

* **Grant access yourself**: give Claude access to all of your repositories or only to specific ones
* **Request access**: if the repository is owned by a GitHub organization you don't administer, ask for access. The organization's administrators receive an email notification from GitHub

After access is granted, pick the repository again.

## Try the connector

After you add repository content, ask Claude something that depends on the code you added. For example:

* Explain how request authentication works in this repository
* Where is the retry logic, and what happens when it gives up?

Claude doesn't see commit history, pull requests, issues, or repository metadata. For the full list, see [Review what Claude retrieves from GitHub](#review-what-claude-retrieves-from-github).

## Keep repository content current

After you add a repository to a project, keep these points in mind as you manage its content in your project knowledge:

* **Sync**: select **Sync now** on the repository in your project knowledge to fetch the latest changes, especially before a new analysis or after major changes to the repository
* **Multiple repositories**: you can add several repositories for broader context, as long as the selected content fits within Claude's context window
* **Lost access**: if you lose access to a repository, you can no longer view its contents in projects where it was added. The repository preview is removed, but your conversation history remains
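
If you plan to add several repositories, a rough size check on your local clones can suggest whether the selection is likely to fit within the context window. The following is a minimal sketch: the helper name `estimate_tokens` is hypothetical, and the ratio of 2.5 characters per token reflects that 1M tokens is roughly 2.5M Unicode characters on Claude's current tokenizer.

```python
from pathlib import Path

# 1M tokens is roughly 2.5M Unicode characters on the current tokenizer.
CHARS_PER_TOKEN = 2.5


def estimate_tokens(paths):
    """Hypothetical helper: roughly estimate tokens for files and folders."""
    total_chars = 0
    for path in map(Path, paths):
        # A file counts on its own; a folder is walked recursively.
        candidates = [path] if path.is_file() else path.rglob("*")
        for file in candidates:
            # Skip subfolder entries and Git's internal data.
            if file.is_file() and ".git" not in file.parts:
                # Bytes that aren't valid UTF-8 are dropped from the count.
                text = file.read_text(encoding="utf-8", errors="ignore")
                total_chars += len(text)
    return int(total_chars / CHARS_PER_TOKEN)
```

For example, `estimate_tokens(["api/src", "web/README.md"])` (hypothetical paths) sizes a folder from one clone and a file from another. Treat the result as a way to compare selections, not as an exact count.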

### Change which files Claude reads in a project

You can change which files and folders Claude reads from a repository you already added to a project.

1. Open the project.
2. In your project knowledge, select the repository.
3. Select the files and folders you want Claude to read.
4. Select **Update**.

## Review what Claude retrieves from GitHub

The table lists what the integration reads from a repository and what it leaves out.

| Retrieved | Not retrieved |
| - | - |
| File names | Commit history |
| File contents | Pull requests |
| Branch content | Issues |
| | Repository metadata |
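
One way to picture the table is as a snapshot of a branch's files without Git's own data. The following is a minimal sketch of that mental model, not how the integration is implemented. It assumes a fresh local clone checked out on the branch you care about, and the helper name `readable_snapshot` is hypothetical.

```python
from pathlib import Path


def readable_snapshot(root):
    """Hypothetical helper: map each file's relative path to its text."""
    # Assumption: root is a fresh clone with no untracked files.
    root = Path(root)
    snapshot = {}
    for file in sorted(root.rglob("*")):
        relative = file.relative_to(root)
        # Commit history is stored under .git, so that folder is left out.
        if file.is_file() and ".git" not in relative.parts:
            snapshot[relative.as_posix()] = file.read_text(
                encoding="utf-8", errors="replace"
            )
    return snapshot
```

Pull requests and issues are stored on GitHub rather than in the working tree, so they never appear in a snapshot like this.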

## Best practices

These habits help when you add repository content to a project:

* **Start small**: begin with a small subset of the codebase to see how Claude interprets your code
* **Select files thoughtfully**: include the files central to your task while keeping the selection within Claude's context window
* **Iterate and refine**: ask follow-up questions when an initial response needs clarification
* **Combine with human expertise**: treat Claude's analysis as a starting point for team discussion
* **Sync regularly**: refresh the GitHub sync periodically, especially before a new analysis or after major repository changes

## Troubleshooting

The GitHub integration is built into Claude and managed from [its own page](https://claude.ai/customize/connectors/integration-github), whether or not you've connected it.

### Add from GitHub doesn't appear in a chat

The **+** menu in a chat shows **Add from GitHub** only after your GitHub account is connected to Claude. Go to the [GitHub integration's page](https://claude.ai/customize/connectors/integration-github) in Claude and select **Connect** or **Add**, whichever the page shows for GitHub. Then open the **+** menu in the chat again.

On Team and Enterprise plans, you can connect your GitHub account only while GitHub is turned on for your organization. If the GitHub integration's page doesn't open, or doesn't let you connect, ask someone who manages your organization's settings to turn it on in [**Organization settings > Connectors**](https://claude.ai/admin-settings/connectors).

### Claude cannot access that resource

Claude couldn't reach the repository you picked or pasted. If the repository exists, it's most likely private and Claude doesn't have access to it yet. Follow [Grant Claude access to a private repository](#grant-claude-access-to-a-private-repository), then pick the repository again.
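
To check whether a repository is public, you can query the GitHub REST API without signing in. The following is a minimal sketch, assuming Python 3.9 or later and a URL of the form `https://github.com/OWNER/REPO`. The helper names `api_url` and `is_public` are hypothetical, and the check is separate from Claude's own access.

```python
import urllib.error
import urllib.request
from urllib.parse import urlparse


def api_url(repo_url):
    """Hypothetical helper: build the REST API URL for a repository."""
    # Assumption: the path starts with /OWNER/REPO on github.com.
    owner, repo = urlparse(repo_url).path.strip("/").split("/")[:2]
    repo = repo.removesuffix(".git")  # Accept clone URLs too.
    return f"https://api.github.com/repos/{owner}/{repo}"


def is_public(repo_url):
    """Hypothetical helper: True if an unauthenticated request succeeds."""
    try:
        with urllib.request.urlopen(api_url(repo_url), timeout=10):
            return True
    except urllib.error.HTTPError as err:
        if err.code == 404:
            return False  # The repository is private or doesn't exist.
        raise  # Other errors, such as rate limiting, are inconclusive.
```

GitHub returns 404 for both private and nonexistent repositories when the request is unauthenticated, so a `False` result means you should check the URL for typos as well as grant access.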

## Next steps

* [Add a connector from the directory](/docs/connectors/getting-started#add-a-connector-from-the-directory): find a connector for another service in the directory and connect it
* [Connectors directory](/docs/connectors/directory): browse verified and community integrations